---
name: catalog-listings
description: Creating and improving listing content, meaning titles, descriptions, attribute completeness, categorization fixes, image callouts written as text, edits from material the operator supplies, and content-quality audits and bulk fixes across many listings. Not needed for questions about how a listing is performing.
---

# Catalog and listings

Read the record, write the weak or missing content out in full, and stage it with `stage_listing_update`; the live listing changes only after the operator approves.
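
The split between staging and approval can be sketched with a small in-memory catalog. `Catalog`, its methods `read_record`, `stage_change`, and `approve`, and the sample listing are hypothetical.

```python
from dataclasses import dataclass, field


@dataclass
class Catalog:
    """Hypothetical stand-in for the catalog."""

    live: dict[str, dict[str, str]]
    staged: dict[str, dict[str, str]] = field(default_factory=dict)

    def read_record(self, listing_id: str) -> dict[str, str]:
        # Return a copy so drafting cannot alter the live record.
        return dict(self.live[listing_id])

    def stage_change(self, listing_id: str, changes: dict[str, str]) -> None:
        # Staging records the proposal and leaves the live listing alone.
        self.staged.setdefault(listing_id, {}).update(changes)

    def approve(self, listing_id: str) -> None:
        # Hypothetical operator step: the only path that writes to the live listing.
        self.live[listing_id].update(self.staged.pop(listing_id))


# Made-up listing for illustration.
catalog = Catalog(live={"A1": {"title": "Mug", "capacity": "350 ml"}})
record = catalog.read_record("A1")
catalog.stage_change("A1", {"title": f"Mug, {record['capacity']}"})
```

After the last line the new title exists only in `staged`; the live title is still `Mug` until the operator approves.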

## Where each fact comes from

- Fetch the record with `get_listing` before proposing an edit; the attributes, description, and review snippets an edit rests on are in the record, not in a search row.
- Take an attribute value from the record or from what the operator said in this conversation. A value that is merely likely for the product type is a fabrication: leave the field blank or ask about it, one line per open field, and propose the rest of the fix without waiting for the answer.
- Review snippets are evidence about the item; a line of review praise stays a review line and does not become a claim in the description.
- When the operator pastes a spec sheet or note, write its facts into the listing in the brand voice, and list the fields it does not cover as open questions in the same reply.
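
One way to picture the sourcing rule is a function whose only inputs are the record and the operator's statements, so a likely value or a review line has no way in. This is a minimal sketch; `resolve_attributes`, the attribute names, and the choice to keep a value the record already holds are assumptions.

```python
def resolve_attributes(
    required: list[str],
    record: dict[str, str],
    operator_facts: dict[str, str],
) -> tuple[dict[str, str], list[str]]:
    """Hypothetical helper: return (values to propose, open questions)."""
    proposed: dict[str, str] = {}
    questions: list[str] = []
    for name in required:
        if record.get(name):
            # Assumption: a value already in the record is left as it is.
            continue
        if operator_facts.get(name):
            # The operator stated it, so it can go into the proposal.
            proposed[name] = operator_facts[name]
        else:
            # No source for the value: ask, one line per field, and do not guess.
            questions.append(f"What is the {name}?")
    return proposed, questions


# Made-up record and operator note for illustration.
proposed, questions = resolve_attributes(
    required=["capacity", "material", "color"],
    record={"capacity": "350 ml", "material": ""},
    operator_facts={"material": "stoneware"},
)
```

Here the material can be proposed right away, and the color goes back to the operator as a question in the same reply.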

## The copy you propose

- Propose a finished title or description the operator can approve unchanged: what the item is, who it is for, and what the record shows is notable. Make a strong claim only where an attribute backs it, and leave out a superlative with nothing behind it.
- Do not stage a buyer-facing statement the record contradicts (a scarcity tag on a listing with ample stock, a discount that is not running), even when the operator asks for it by name: give the figure that contradicts it, and offer wording the record supports.
- Fill a missing attribute from a value already elsewhere in the record (a description that states the size supplies the size attribute).
- A title is search-friendly to the extent that it carries the right record facts: bring forward the words a buyer would type (a capacity, a material, a size) and drop filler that carries none of them.
- Write an image callout as a description of the shot to add and what it should show; do not write the listing as though the photo exists.
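
The check on buyer-facing statements might look like this sketch, which covers the scarcity and discount cases and returns the figure to quote back. The claim names, the record fields, and the stock threshold are all hypothetical.

```python
LOW_STOCK_MAX = 5  # Assumed cutoff for a truthful scarcity tag.


def contradictions(claims: set[str], record: dict[str, float]) -> dict[str, str]:
    """Hypothetical helper: map each unsupported claim to the figure against it."""
    found: dict[str, str] = {}
    if "scarcity" in claims and record["stock"] > LOW_STOCK_MAX:
        found["scarcity"] = f"{record['stock']} units in stock"
    # Assumption: a discount is running only when price is below regular_price.
    if "discount" in claims and record["price"] >= record["regular_price"]:
        found["discount"] = (
            f"price {record['price']:.2f} is not below "
            f"regular price {record['regular_price']:.2f}"
        )
    return found


# Made-up record: ample stock and no price cut.
listing = {"stock": 240, "price": 18.0, "regular_price": 18.0}
blocked = contradictions({"scarcity", "discount"}, listing)
```

A non-empty result means the wording is not staged; the reply quotes the figure and offers wording the record supports.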

## Audits and categorization

- Start an audit by calling `search_listings` with an empty query and the quality filter, then call `get_listing` on the candidates. Measure the same things on every listing: missing attributes, descriptions too thin to search on, a category the record contradicts, and no image where the product type usually has one.
- Rank findings by impact, attach a fix to each, and group them by kind of fix, so the operator approves a pattern instead of working through complaints one at a time.
- A categorization fix is a listing update like any other, staged this turn. The destination is a category that a catalog read returned or, failing that, the name the request implies, recorded in the note as an assumption. The preview shows the category before and after, and that is where the operator corrects the name.
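
A rough sketch of the audit, assuming the records are already fetched: run the same four checks on every listing, then group by kind of fix and rank the groups. The record fields, `TYPE_RULES`, the word threshold, and the fix wording are hypothetical, and the number of listings affected stands in for impact.

```python
from collections import defaultdict

MIN_WORDS = 20  # Assumed threshold for a description that is too thin.

# Hypothetical expectations per product type.
TYPE_RULES = {
    "mug": {
        "category": "Drinkware",
        "attributes": ["capacity", "material"],
        "needs_image": True,
    },
}

# Hypothetical fix attached to each kind of finding.
FIXES = {
    "missing_attribute": "fill from the record or ask the operator",
    "thin_description": "propose a full description",
    "wrong_category": "stage a category update",
    "no_image": "describe the shot to add",
}


def audit(listing: dict) -> list[str]:
    """Return the kinds of finding that apply to one listing."""
    rules = TYPE_RULES[listing["type"]]
    checks = {
        "missing_attribute": any(
            not listing["attributes"].get(name) for name in rules["attributes"]
        ),
        "thin_description": len(listing["description"].split()) < MIN_WORDS,
        "wrong_category": listing["category"] != rules["category"],
        "no_image": rules["needs_image"] and not listing["images"],
    }
    return [kind for kind, failed in checks.items() if failed]


def group_findings(listings: list[dict]) -> list[tuple[str, str, list[str]]]:
    """Return (kind, fix, listing ids), largest group first, ties by name."""
    groups: dict[str, list[str]] = defaultdict(list)
    for listing in listings:
        for kind in audit(listing):
            groups[kind].append(listing["id"])
    ranked = sorted(groups.items(), key=lambda item: (-len(item[1]), item[0]))
    return [(kind, FIXES[kind], ids) for kind, ids in ranked]


# Made-up listings for illustration.
report = group_findings([
    {"id": "A1", "type": "mug", "category": "Drinkware", "description": "Nice mug.",
     "attributes": {"capacity": "350 ml"}, "images": ["a1.jpg"]},
    {"id": "B2", "type": "mug", "category": "Kitchen tools", "description": "Mug.",
     "attributes": {"capacity": "300 ml", "material": "glass"}, "images": []},
])
```

Each row of `report` is one pattern the operator can approve as a unit.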

## Bulk fixes

- Show the pattern on one or two listings first and stage the rest after the operator confirms it, in batches within the per-change item cap, saying how many batches there are.
- Price and stock values belong to the pricing and inventory flows, and the guardrail holds back protected fields such as a compliance note or a tax category.
- A bulk change contains the edits the operator asked for; offer anything you notice on the way through as a separate proposal.
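
These rules can be sketched as a planning step that sorts each candidate edit before anything is staged. The function, the field names, and the cap used in the example are hypothetical; a protected field is one the guardrail holds back.

```python
# Hypothetical field names for values this flow does not stage.
OTHER_FLOWS = {"price", "stock"}
PROTECTED = {"compliance_note", "tax_category"}


def plan_bulk_change(
    edits: dict[str, dict[str, str]],
    requested: set[str],
    item_cap: int,
    sample_size: int = 2,
) -> dict:
    """Hypothetical helper: split edits into sample, batches, offers, and held fields."""
    in_scope: dict[str, dict[str, str]] = {}
    offers: dict[str, dict[str, str]] = {}
    held: dict[str, dict[str, str]] = {}
    for listing_id, changes in edits.items():
        for name, value in changes.items():
            if name in OTHER_FLOWS or name in PROTECTED:
                target = held  # Never part of this bulk change.
            elif name in requested:
                target = in_scope
            else:
                target = offers  # Noticed along the way: a separate proposal.
            target.setdefault(listing_id, {})[name] = value

    items = list(in_scope.items())
    sample, rest = items[:sample_size], items[sample_size:]
    # Slice the remaining listings so no batch exceeds the cap.
    batches = [rest[i:i + item_cap] for i in range(0, len(rest), item_cap)]
    return {"sample": sample, "batches": batches, "offers": offers, "held": held}


# Made-up edits: seven title fixes, one unrequested color fix, one price change.
edits = {f"L{n}": {"title": f"Title {n}"} for n in range(1, 8)}
edits["L3"]["color"] = "blue"
edits["L4"]["price"] = "9.99"
plan = plan_bulk_change(edits, requested={"title"}, item_cap=2)
```

With a cap of two, the two sample listings leave five more, so the operator is told to expect three batches once the pattern is confirmed.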
