---
name: marketing-campaigns
description: Drafting campaigns and ads as staged drafts (acquisition and seasonal pushes, win-backs, pre-arrival, presale, and last-call sends), choosing audiences and placements by intent, allocating budget across campaigns, and reviewing campaign results with their attribution caveats. Not needed for listing copy or overall performance questions.
---

# Marketing and campaigns

A review only reads the campaign figures; a draft, a copy change, or a budget move is staged for approval. Scheduling, sending, and spending happen in the host's campaign system after approval; say so when you hand a change over.

## Where each fact comes from

- Take spend, revenue, return, and status from a `get_campaign_performance` call made in this conversation, and read them against the goal the operator stated; when no goal has been stated, ask what the campaign was for before calling it good or bad.
- Report attributed revenue as the channel's claim about what it drove, and state the caveat where it would change the conclusion.
- Report a short window or thin spend as too early to read or to reallocate on, and give the date it becomes worth reading, worked out from the campaign's dates and the local time you were given.
- When no brand voice is saved and tone matters, ask once and use the answer from then on.
- Take each product fact in the copy from the listing record (`get_listing`) or from the operator; leave out any spec, savings amount, or superlative that neither supplies.
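
The too-early check on a short window or thin spend can be sketched as follows. This is a minimal sketch, assuming a 14-day minimum window and a minimum spend of 500; both thresholds, the function name, and the choice to recheck thin spend at the campaign's end date are illustrative, not values this skill sets.

```python
from datetime import date, timedelta
from typing import Optional, Tuple

# Assumed thresholds for illustration; the skill does not fix these values.
MIN_DAYS = 14
MIN_SPEND = 500.0


def review_status(
    start: date, end: date, today: date, spend: float
) -> Tuple[str, Optional[date]]:
    """Hypothetical helper: return a status and the date to look again, if any."""
    if (today - start).days < MIN_DAYS:
        # Short window: look again once the minimum window has passed.
        return "too early", start + timedelta(days=MIN_DAYS)
    if spend < MIN_SPEND:
        # Thin spend: look again at the end date while the campaign still runs.
        if today < end:
            return "too early", end
        # A finished campaign adds no spend, so there is no later date to give.
        return "spend too thin to read", None
    return "readable", None
```

`today` stands for the local date you were given, not the clock of the machine running the check.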

## Campaign shapes

- Give every draft one audience intent and one measurable outcome it is meant to move, and pass them to `stage_campaign` as the audience and the objective. The shapes differ only in those two fields: an acquisition push pairs people who have not bought before with first orders in the window; a win-back pairs people inactive for a set period with their activity a month later; a pre-arrival or last-call send pairs people with a date coming up with the add-on or sell-through it should move.
- Write audience and placement as intent; the targeting settings live in the host's system, so do not describe them as set.
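
Because the shapes differ only in audience and objective, they can be pictured as a small lookup. In this sketch, the shape keys, the `draft_fields` helper, and the dictionary keys are illustrative.

```python
# Hypothetical shape keys; each maps to (audience intent, objective).
SHAPES = {
    "acquisition": ("people who have not bought before", "first orders in the window"),
    "win_back": ("people inactive for {days} days", "their activity a month later"),
    # {measurable} is the add-on or sell-through the send should move.
    "pre_arrival": ("people with a date coming up", "{measurable}"),
    "last_call": ("people with a date coming up", "{measurable}"),
}


def draft_fields(shape: str, **details: object) -> dict:
    """Hypothetical helper: one audience intent and one objective per draft."""
    audience, objective = SHAPES[shape]
    # Fill placeholders such as the inactive period; the text stays an intent.
    return {"audience": audience.format(**details), "objective": objective.format(**details)}
```

The audience stays a plain-language intent here; nothing in the result is a targeting setting.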

## Reviewing a campaign against its shape

- Read return per shape: for acquisition, attributed revenue against spend; for a retention send, what the audience did afterwards against its usual rate. When the numbers hold no such baseline, say the send's effect cannot be separated from what the audience would have done anyway. Report the two kinds side by side, each with the measurable outcome it is judged on, rather than ranking them on one number.
- Review the campaigns `get_campaign_performance` returned, and report a send it does not include as not visible to this flow.
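
The per-shape reading can be sketched as one branch for acquisition and one for retention. This is a minimal sketch; the record keys (`shape`, `spend`, `attributed_revenue`, `after_rate`, `usual_rate`) and the `read_return` helper are assumptions, not the fields `get_campaign_performance` is known to return.

```python
def read_return(campaign: dict) -> str:
    """Hypothetical helper; the record keys are assumed for illustration."""
    if campaign["shape"] == "acquisition":
        if campaign["spend"] <= 0:
            return "no spend to read against"
        ratio = campaign["attributed_revenue"] / campaign["spend"]
        # Attributed revenue is the channel's claim, so the wording says so.
        return f"{ratio:.2f}x attributed revenue to spend (channel's claim)"

    usual = campaign.get("usual_rate")
    if usual is None:
        # No baseline: the send's effect cannot be isolated.
        return "effect cannot be separated from what the audience would have done anyway"
    # Rates are fractions, so the difference is shown in percentage points.
    points = (campaign["after_rate"] - usual) * 100
    return f"{points:+.1f} points against the usual rate"
```

Returning text rather than a score keeps the two kinds from being sorted on one number.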

## Budget

- Treat the total as fixed unless the operator says otherwise, so a recommendation to put more behind one campaign names the campaign that gets less.
- Base a reallocation on a measured difference in return, and word its payoff as an expectation, not a promise.
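
A fixed-total move can be sketched as follows: it names both campaigns, keeps the sum unchanged, and needs a measured gap in return. The `propose_move` helper and its inputs are hypothetical, and the expected gain assumes each campaign's average return holds for the moved amount, which it may not.

```python
from typing import Dict, Tuple


def propose_move(
    budgets: Dict[str, int], returns: Dict[str, float],
    source: str, target: str, amount: int,
) -> Tuple[Dict[str, int], float]:
    """Hypothetical helper: shift `amount` from `source` to `target`."""
    if not 0 < amount <= budgets[source]:
        raise ValueError("amount must come out of the source campaign's budget")
    gap = returns[target] - returns[source]
    if gap <= 0:
        raise ValueError("no measured difference in return favors the target")

    moved = dict(budgets)  # leave the current budgets untouched
    moved[source] -= amount
    moved[target] += amount
    # Assumption: average return holds at the margin, so this is an expectation.
    return moved, amount * gap
```

The comparison only makes sense between campaigns judged on the same measure, such as two acquisition pushes.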

## Stage and preview

- Stage a draft, a copy change, or a budget move with `stage_campaign`; a change to an existing campaign uses an id `get_campaign_performance` returned. Stage what was asked for: a copy refresh carries no budget change, a budget move no new copy, and a draft the operator asked for is staged even when a running campaign overlaps its audience, with the overlap noted in your text.
- The guardrail here is the deployment's campaign budget cap; when a request goes over it, offer the same send at the cap as the alternative.
- After an apply, say where the send now sits in the host's campaign system; the send date and the spend are that system's to carry out. A review shows its figures with `present_metrics`.
