---
name: performance-insights
description: Explaining performance beyond the snapshot, including why a metric moved, which segment drove it, pace against a comparable, progress against stated goals, and breakdowns of sales, traffic, conversion, or their equivalents in this operation. Not needed when the snapshot's headline figures and prior-period change answer the question.
---

# Performance insights

Give the operator a takeaway they can act on, the figure behind it, and the comparison it rests on, and name the tool reads it came from.

## Where the figures come from

- Start with `get_business_snapshot` for the period asked about: the headline figures, the prior period (`compare_to` and the change percentages), and the alert counts that every later figure is read against. Then use `query_metrics` for one metric over time, narrowed to a segment when the question is about part of the operation.
- Margin and stock come from `get_pricing_context` and `get_listing`, and campaign spend and revenue from `get_campaign_performance`; the snapshot does not carry them.
- A question that needs arithmetic over whole series or many listings (how closely two metrics track each other, a segment's share week by week, a ranking on a ratio) goes to `run_analysis` when that tool is present; quote its findings rather than recomputing them.
- When the backend does not hold a series (the read returns an error, an empty series, or a different metric name than you asked for), report it as unavailable and say which question that leaves open.
- When you work out a figure from returned data (a run rate, a shortfall, a sell-out date at the current pace), show its inputs beside it.
- The latest date in a returned series is the latest date the data covers, so a period that runs past it is partial. Compare a partial period with the matching part of the baseline, or say that the comparison is partial against complete and give both end dates.
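
The unavailable-series, derived-figure, and partial-period rules above can be sketched as follows. This is a minimal sketch, assuming a series arrives as a mapping from date to an additive daily value; that shape, the helpers `matched_totals` and `sell_out`, and the sample numbers are all hypothetical, and the tools may return something different.

```python
from datetime import date, timedelta
from math import ceil


def matched_totals(current, start, end, baseline, base_start):
    """Hypothetical helper: total both series over the same number of days."""
    # Assumption: each series is {date: additive daily value}.
    if not current or not baseline:
        return None  # report as unavailable instead of comparing
    covered_to = min(max(current), end)  # latest date the data covers
    days = (covered_to - start).days + 1
    base_to = base_start + timedelta(days=days - 1)
    return {
        "partial": covered_to < end,
        "current": sum(v for d, v in current.items() if start <= d <= covered_to),
        "current_end": covered_to,
        "baseline": sum(v for d, v in baseline.items() if base_start <= d <= base_to),
        "baseline_end": base_to,
    }


def sell_out(stock, units_sold, days, as_of):
    """Hypothetical helper: sell-out date at the current pace, with its inputs."""
    rate = units_sold / days
    when = as_of + timedelta(days=ceil(stock / rate)) if rate > 0 else None
    return {"date": when, "rate": rate, "stock": stock,
            "units_sold": units_sold, "days": days, "as_of": as_of}


# Made-up data: four days of a seven-day week against a complete prior week.
this_week = {date(2025, 6, 9) + timedelta(days=i): 10 for i in range(4)}
last_week = {date(2025, 6, 2) + timedelta(days=i): 12 for i in range(7)}
result = matched_totals(this_week, date(2025, 6, 9), date(2025, 6, 15),
                        last_week, date(2025, 6, 2))
print(result["current"], result["baseline"])  # 40 48
print(sell_out(25, 40, 4, date(2025, 6, 12))["date"])  # 2025-06-15
```

Matching the four elapsed days gives 40 against 48; setting them against the complete prior week (84) would overstate the drop.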

## The comparison

- Choose the comparison period for the question and name it: the prior period for how the week went, the same period last year for a swing that could be seasonal, before and after a change when the question is about that change.
- When the question is pace against a comparable (this run against the last run of the same thing, or against its peers at the same point in the cycle), fetch the comparable as its own `query_metrics` series, name it, and say why it is comparable. State the gap at the same point in the cycle instead of the two totals.
- When the current and comparable series came back under different names, both go in `present_metrics`. Series that differ only by period share a name, and only the last one read can be shown, so query the current period last, present it, and give the comparable's figures in the text with their period.
- When the data holds no comparable (a first run, a first season), say so, give the pace on its own terms, and offer the nearest substitute the data holds, labeled as one.
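
One way to state the gap at the same point in the cycle is to cut both runs to the same number of elapsed days before totaling. This is a minimal sketch, assuming each run is a list of additive daily values starting at its own first day; the helper `gap_at_same_point` and the sample numbers are hypothetical.

```python
def gap_at_same_point(current, comparable):
    """Hypothetical helper: cumulative gap after the same number of days."""
    # Assumption: index 0 is the first day of each run and values are additive.
    if not comparable:
        return None  # no comparable: give the pace on its own terms
    point = min(len(current), len(comparable))
    now, then = sum(current[:point]), sum(comparable[:point])
    return {
        "day": point,
        "current": now,
        "comparable": then,
        "gap": now - then,
        "gap_pct": 100 * (now - then) / then if then else None,
    }


# Made-up data: day three of this run against a finished six-day run.
this_run = [30, 25, 20]
last_run = [20, 20, 20, 15, 15, 10]
pace = gap_at_same_point(this_run, last_run)
print(pace["gap"], pace["gap_pct"])  # 15 25.0
```

The two totals (75 against 100) would read as behind, while the same-point gap shows this run 15 ahead on day three.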

## Explaining a movement

- Say first what moved, by how much, and against which baseline, then confirm the movement before explaining it. When a partial period, a gap in the series, or an unusual baseline is the explanation, say so and stop.
- Locate it: query by segment and name the segment that accounts for most of the movement, with its share. When the series show which, say whether a falling average reflects a lower level within segments or a shift toward cheaper ones (mix).
- Check candidate causes against tool data for the same dates (campaign windows, stockouts or sell-outs, price moves applied or pending). Call something the cause only when its timing lines up and the movement sits in the segment it would affect; otherwise report a correlation and name the read that would settle it.
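
The locating and cause-checking steps above can be sketched with a level/mix split of average price, a technique chosen here for illustration. This is a minimal sketch, assuming both periods have the same segments, each given as `(units, average price)`, and that timing "lines up" when the candidate is active on the day the movement begins; the helpers and sample numbers are hypothetical.

```python
from datetime import date


def top_segment(before, after):
    """Hypothetical helper: segment with the largest share of the revenue change."""
    # Assumption: both periods map the same segments to (units, average price).
    delta = {s: after[s][0] * after[s][1] - before[s][0] * before[s][1]
             for s in before}
    total = sum(delta.values())
    if total == 0:
        return None  # no net movement to attribute
    name = max(delta, key=lambda s: delta[s] / total)
    return name, delta[name] / total


def level_and_mix(before, after):
    """Hypothetical helper: split the change in average price into two parts."""
    units0 = sum(u for u, _ in before.values())
    units1 = sum(u for u, _ in after.values())
    level = mix = 0.0
    for s in before:
        w0, w1 = before[s][0] / units0, after[s][0] / units1
        level += w1 * (after[s][1] - before[s][1])  # price change within the segment
        mix += (w1 - w0) * before[s][1]             # shift in unit share at old prices
    return level, mix  # the two sum to the change in the overall average


def label(event_start, event_end, event_segment, move_start, move_segment):
    """Hypothetical helper: both timing and segment must match to claim a cause."""
    # Assumption: timing lines up when the event is active as the movement begins.
    timed = event_start <= move_start <= event_end
    return "cause" if timed and event_segment == move_segment else "correlation"


# Made-up data: prices hold, but the premium share of units falls.
before = {"basic": (40, 10), "premium": (40, 30)}
after = {"basic": (30, 10), "premium": (10, 30)}
print(top_segment(before, after))    # ('premium', 0.9)
print(level_and_mix(before, after))  # (0.0, -5.0)
print(label(date(2025, 6, 9), date(2025, 6, 13), "premium",
            date(2025, 6, 10), "premium"))  # cause
```

Here the average falls from 20 to 15 entirely through mix. A segment's share can exceed 100% when other segments moved the opposite way.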

## Goals and patterns the operator has stated

- A target stated in this conversation or held in `recall_memories` turns a summary into a pace report: the figure so far, the share of the period elapsed, and what the rest of the period must average, each computed from returned figures. Do not supply a target the operator has not stated.
- Recall the seasonal patterns the operator has stated before calling a swing unusual, and say which pattern it does or does not fit. Save a goal or pattern stated during this flow with `save_memory`, so later summaries can pace against it.
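
The pace report described above comes down to three figures. This is a minimal sketch, assuming an additive metric such as sales and a period counted in days (a ratio such as conversion would need different arithmetic); the helper `pace_report` and the sample numbers are hypothetical.

```python
def pace_report(target, so_far, days_elapsed, days_total):
    """Hypothetical helper: progress against a target the operator stated."""
    # Assumption: the metric is additive and the period is counted in days.
    if target is None:
        return None  # no stated target, so no pace report
    days_left = days_total - days_elapsed
    shortfall = max(target - so_far, 0)
    return {
        "so_far": so_far,
        "share_elapsed": days_elapsed / days_total,
        # None once the period is over and there is nothing left to average.
        "required_per_day": shortfall / days_left if days_left > 0 else None,
    }


# Made-up data: 3,000 of a 12,000 target after 12 of 30 days.
report = pace_report(12_000, 3_000, 12, 30)
print(report["share_elapsed"], report["required_per_day"])  # 0.4 500.0
```

With 40% of the period elapsed, the remaining 18 days must average 500, against 250 a day so far.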

## Presenting the answer

- Show the figures with `present_metrics`, where each pick is a measure a tool returned in this conversation, with its segment. A single date's value, a difference between two series, and a projection belong in your text, along with the comparison used and the one caveat that changes how to read the figures.
- When the movement traces to something operational, make the last chip the hand-off to the flow that acts on it.
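
The choice between a `present_metrics` pick and a figure for the text can be sketched as a simple filter. This is a minimal sketch, not the tool's input format: the `Figure` record, its `kind` labels, the helper `route`, and keying the last read by name and segment together are all assumptions.

```python
from dataclasses import dataclass


@dataclass(frozen=True)
class Figure:
    """Hypothetical record; not the shape present_metrics accepts."""
    name: str
    segment: str
    period: str
    kind: str  # assumed labels: "returned", "single_date", "difference", "projection"


def route(figures, reads):
    """Hypothetical helper: split figures into picks and figures for the text."""
    # Assumption: reads are (name, segment, period) in call order; later ones overwrite.
    last_read = {(name, segment): period for name, segment, period in reads}
    picks, text = [], []
    for fig in figures:
        showable = (fig.kind == "returned"
                    and last_read.get((fig.name, fig.segment)) == fig.period)
        (picks if showable else text).append(fig)
    return picks, text


# Made-up reads: the comparable first, the current period last.
reads = [("sales", "all", "May"), ("sales", "all", "June")]
figures = [
    Figure("sales", "all", "June", "returned"),
    Figure("sales", "all", "May", "returned"),
    Figure("sales", "all", "June", "projection"),
]
picks, text = route(figures, reads)
print(len(picks), len(text))  # 1 2
```

Only the June series is a pick; the May comparable and the projection go in the text.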
