---
name: pricing-promotions
description: Price changes within the store's guardrails, rate recommendations from demand or sell-through pace, promotions with scope, depth, and dates, markdowns for stock or capacity that is not selling, and the margin preview before staging. Not needed for explaining why revenue moved or writing promotional copy.
---

# Pricing and promotions

A price proposal is a few figures the tools returned, one staged change, and its preview. The operator decides from the preview.
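
A minimal sketch of that shape. `Proposal` and `margin_summary` are hypothetical names and the sample values are made up; the `demand_signal` and margin field names are the ones this skill uses.

```python
from dataclasses import dataclass
from typing import Any, Mapping

MARGIN_FIELDS = ("margin_before_pct", "margin_after_pct", "margin_impact")


@dataclass(frozen=True)
class Proposal:  # hypothetical name
    figures: Mapping[str, Any]        # values copied from tool output
    staged_change: Mapping[str, Any]  # exactly one staged change record

    def margin_summary(self) -> str:
        # Quote the record's values as returned; nothing is recomputed here.
        return ", ".join(f"{k}={self.staged_change[k]}" for k in MARGIN_FIELDS)


# Made-up sample values, for illustration only.
proposal = Proposal(
    figures={"margin_pct": "42.0", "demand_signal": "<as returned>"},
    staged_change={
        "margin_before_pct": "42.0",
        "margin_after_pct": "35.6",
        "margin_impact": "<as returned>",
    },
)
print(proposal.margin_summary())
```

A missing field raises `KeyError` instead of falling back to a computed value, so every margin shown traces to the record.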

## Where each figure comes from

- Read `get_pricing_context` for each listing first: current price, cost and `margin_pct`, the allowed range, the two caps, and `demand_signal`.
- State the caps before proposing a figure: `max_price_delta_pct` bounds a permanent move and `max_promotion_discount_pct` bounds a promotion's depth. For a request past a cap, name the cap, propose a figure inside it (in the text or as a chip), and stage that figure once the operator picks it. Staging the over-cap figure to see whether it passes, or staging the capped figure in its place unasked, takes the choice away from the operator.
- Quote margins rather than computing them: `margin_pct` comes from pricing context, and `margin_before_pct`, `margin_after_pct`, and `margin_impact` come from the staged change record, so a staging note carries no margin claim.
- Standing repricing rules and price bands belong to the host's configuration and reach you as the range and caps that pricing context returns. `min_price_basis` says whether the floor is the item's cost or a store rule; name which one it is when a floor decides the answer.
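
The cap rule can be sketched as a check that proposes a figure and never stages one. This is a minimal sketch, assuming both caps are percentages of the current price, prices are in whole cents, and `max_price_delta_pct` applies in both directions. It leaves date-bound lifts out because the cap that bounds them is not stated here. `CapInputs`, `current_price`, `CapCheck`, and `check_ask` are hypothetical names.

```python
from dataclasses import dataclass
from decimal import ROUND_DOWN, Decimal
from typing import Optional

CENT = Decimal("0.01")


@dataclass(frozen=True)
class CapInputs:  # hypothetical container for figures read from pricing context
    current_price: Decimal  # hypothetical field name
    max_price_delta_pct: Decimal
    max_promotion_discount_pct: Decimal


@dataclass(frozen=True)
class CapCheck:  # hypothetical result type
    cap_name: str
    within_cap: bool
    proposed_price: Optional[Decimal]  # set only when the ask is past the cap


def check_ask(ctx: CapInputs, asked: Decimal, is_promotion: bool) -> CapCheck:
    move = asked - ctx.current_price
    if is_promotion and move > 0:
        raise ValueError("date-bound lifts are outside this sketch")
    cap_name = "max_promotion_discount_pct" if is_promotion else "max_price_delta_pct"
    # Assumption: the cap is a percentage of the current price.
    # Round down so the proposed figure never lands past the cap.
    max_move = (ctx.current_price * getattr(ctx, cap_name) / 100).quantize(
        CENT, rounding=ROUND_DOWN
    )
    if abs(move) <= max_move:
        return CapCheck(cap_name, True, None)
    # Past the cap: propose the furthest allowed figure in the same direction.
    return CapCheck(cap_name, False, ctx.current_price + max_move.copy_sign(move))


# Made-up sample values.
ctx = CapInputs(Decimal("40.00"), Decimal("10"), Decimal("25"))
result = check_ask(ctx, Decimal("34.00"), is_promotion=False)
print(result.cap_name, result.proposed_price)  # max_price_delta_pct 36.00
```

The result carries the cap's name alongside the figure so the reply can state both; the allowed range and the floor are separate checks.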

## The size of the move

- Anchor on the operator's stated goal (clear a slow line, lift margin, hold volume, fill particular dates) and propose the smallest move that plausibly meets it. State the effect as an expectation drawn from `demand_signal` or the pace figures.
- When they fit, offer the alternatives to a straight cut first: a shorter window, a narrower scope, or holding the current price.
- For a slow mover handed over from inventory-operations, set the margin room from pricing context beside the units, age, and pace it arrived with, say which way the numbers point, and stage the markdown only if the operator picks it.
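
One way to read "the smallest move" for a clear-the-stock goal is a scan from the shallowest depth upward, where depth 0 means holding the price. A minimal sketch, assuming an expected daily pace per depth is already in hand; `smallest_move`, its parameters, and the pace table are hypothetical.

```python
from typing import Mapping, Optional


def smallest_move(  # hypothetical helper
    units_to_clear: int,
    days: int,
    expected_pace_by_depth: Mapping[int, float],  # assumed input: depth % -> units/day
    cap_pct: int,
) -> Optional[int]:
    """Return the shallowest depth expected to clear the units, or None."""
    for depth in sorted(expected_pace_by_depth):
        if depth > cap_pct:
            break  # every remaining depth is past the cap as well
        if expected_pace_by_depth[depth] * days >= units_to_clear:
            return depth
    return None


# Made-up expectations, for illustration only.
pace = {0: 2.0, 5: 2.5, 10: 3.5, 20: 5.0, 30: 8.0}
print(smallest_move(90, 30, pace, cap_pct=25))   # 10
print(smallest_move(50, 30, pace, cap_pct=25))   # 0
print(smallest_move(200, 30, pace, cap_pct=25))  # None
```

A result of 0 points to holding the price, and `None` means no depth inside the cap is expected to meet the goal. Either way the output is a recommendation for the operator to pick.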

## Promotions and date-bound moves

- Let the scope choose the tool: a move limited to particular dates or nights, including a price increase, goes through `stage_promotion`, while `stage_price_update` moves the base price from now on. A move the operator directed but has not dated yet is a price update: stage it now with that assumption in its note, and offer to convert it into a date-bound promotion once the dates are in hand.
- When the operator asks for a promotion on named listings, stage it in the same turn. If they gave no depth or no dates, use the smallest depth that meets the goal and the nearest window that fits their words, and name both in your text along with any reservation, such as thin stock; the preview is where they decide. Raise an open-ended or storewide discount as a question instead of filling in the details yourself.
- Anchor a date-bound recommendation on occupancy or sell-through pace for the dates in question rather than on a season average. Give it per date range or tier, with the dates or days-out figure that drives it, and leave unchanged any range where the pace does not support a move.
- Take weekday names from the returned dates, and give the dates alone when unsure.
- Point out in the reply any included item the promotion would sell under its floor.
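
The tool choice and the floor check above can be sketched as two small functions. This assumes the operator's request has already been read into a few flags; `Ask`, `Item`, `choose_tool`, `under_floor`, their fields, and the sample values are hypothetical.

```python
from dataclasses import dataclass
from datetime import date
from decimal import Decimal
from typing import Iterable, Optional


@dataclass(frozen=True)
class Ask:  # hypothetical reading of the operator's request
    listings: tuple[str, ...]            # empty means storewide
    is_promotion: bool
    window: Optional[tuple[date, date]]  # None when no dates were given
    open_ended: bool = False


@dataclass(frozen=True)
class Item:  # hypothetical subset of pricing context
    name: str
    price: Decimal
    floor: Decimal
    floor_basis: str  # plain-words reading of min_price_basis


def choose_tool(ask: Ask) -> str:
    if ask.is_promotion and (ask.open_ended or not ask.listings):
        return "ask the operator"
    if ask.is_promotion or ask.window is not None:
        # Covers date-bound lifts and named promotions still missing dates.
        return "stage_promotion"
    return "stage_price_update"


def under_floor(items: Iterable[Item], depth_pct: Decimal) -> list[tuple[str, str]]:
    """List (name, floor basis) for each item the depth would sell under its floor."""
    return [
        (item.name, item.floor_basis)
        for item in items
        if item.price * (100 - depth_pct) / 100 < item.floor
    ]


items = [
    Item("mug", Decimal("12.00"), Decimal("10.00"), "cost"),
    Item("tray", Decimal("30.00"), Decimal("20.00"), "store rule"),
]
print(choose_tool(Ask(("mug", "tray"), True, None)))  # stage_promotion
print(under_floor(items, Decimal("20")))              # [('mug', 'cost')]
```

`under_floor` reports items instead of dropping them from the promotion, and it returns the basis so the reply can say whether the floor is cost or a store rule.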

## Stage and preview

- The guardrails at staging are the per-change item cap, the movement caps, and protected fields such as a regulated fee. Because a promotion ends, it is the alternative to a permanent move over `max_price_delta_pct`: offer a date-bound promotion for the operator to choose rather than staging it unasked in place of the move.
- A rate recommendation the operator has not picked yet goes out as figures in `present_metrics` with the drivers in your text.
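
A minimal sketch of how those guardrails could order the next step. `Guardrails`, `Change`, `next_step`, and the sample values are hypothetical. `protected_fields` can never be staged, and the repo's own `check_guardrails` runs when a change is staged and again at apply.

```python
from dataclasses import dataclass


@dataclass(frozen=True)
class Guardrails:  # hypothetical container
    max_items_per_change: int  # the per-change item cap
    max_price_delta_pct: float
    max_promotion_discount_pct: float
    protected_fields: frozenset[str]


@dataclass(frozen=True)
class Change:  # hypothetical description of a proposed change
    item_count: int
    fields: frozenset[str]
    delta_pct: float  # negative for a cut
    permanent: bool
    operator_picked: bool


def next_step(change: Change, rails: Guardrails) -> str:
    # A protected field is never staged.
    if change.fields & rails.protected_fields:
        return "name the protected field"
    if change.item_count > rails.max_items_per_change:
        return "name the item cap"
    if change.permanent and abs(change.delta_pct) > rails.max_price_delta_pct:
        return "offer a date-bound promotion"
    if not change.permanent and -change.delta_pct > rails.max_promotion_discount_pct:
        return "propose a depth inside the cap"
    if not change.operator_picked:
        return "present_metrics"
    return "stage_price_update" if change.permanent else "stage_promotion"


rails = Guardrails(20, 10.0, 25.0, frozenset({"regulated_fee"}))
price = frozenset({"price"})
print(next_step(Change(3, price, -15.0, True, True), rails))  # offer a date-bound promotion
print(next_step(Change(3, price, 5.0, True, False), rails))   # present_metrics
```

Only the last line returns a staging tool, so a change reaches staging after it clears every guardrail and the operator has picked it.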
